# Changelog

This workspace contains multiple Anthropic C# SDK packages. Each package maintains its own changelog:

- **[Anthropic](src/Anthropic/CHANGELOG.md)** - Core Anthropic SDK
- **[Anthropic.Bedrock](src/Anthropic.Bedrock/CHANGELOG.md)** - Bedrock provider
- **[Anthropic.Foundry](src/Anthropic.Foundry/CHANGELOG.md)** - Foundry provider
- **[Anthropic.Vertex](src/Anthropic.Vertex/CHANGELOG.md)** - Vertex AI provider
- **[Anthropic.Aws](src/Anthropic.Aws/CHANGELOG.md)** - AWS provider
- **[Anthropic.GoogleCloud](src/Anthropic.GoogleCloud/CHANGELOG.md)** - Google Cloud provider
- **[Anthropic.Mcp](src/Anthropic.Mcp/CHANGELOG.md)** - MCP helpers

See each package's changelog for its release notes and version history.
