# Working in this repository

Context for contributors (human or AI) on how this SDK is put together, plus the things reviews most often come back to. Setup instructions live in [CONTRIBUTING.md](CONTRIBUTING.md).

## Overview

- The official C#/.NET SDK for the Claude API. Much of it is generated from the OpenAPI spec, with hand-written helpers, adapters, credentials, and platform clients layered on top.
- Generated files are safe to edit. New generator output is git-merged with custom changes rather than overwriting them, so fix things where they live; a collision is just a merge conflict.
- Bugs that originate upstream are worth flagging as such even when a local patch lands first. A real API response the SDK's generated types can't deserialize or validate (a missing "required" field, an unknown enum member, a nullability mismatch) points at the OpenAPI spec. Broken generated infrastructure (retries, SSE parsing, serialization, disposal) points at the generator, and fixing it there fixes every SDK.
- PRs target the default branch (`main` on the public repo). `next` belongs to release automation: don't open PRs against it or push to it, because a commit that lands there outside the release flow breaks the sync. Rebase onto the current default branch before asking for review; a stale base shows up as dozens of unrelated "changed" files.
- Package versions (`VersionPrefix`, `.release-please-manifest.json`) and the per-package `src/*/CHANGELOG.md` files are written by release automation. What gets built, packed, and published is whatever is in the root `Anthropic.sln`; a new package additionally needs entries in `release-please-config.json` and the manifest, plus a line in the hand-maintained root `CHANGELOG.md` index.

## Build, test, lint

- The entry points are `./scripts/{bootstrap,build,test,format,lint}` (see CONTRIBUTING.md); `build` compiles `Anthropic.sln` and `examples/Anthropic.Examples.sln`. Run `format` and `lint` before pushing changes to C# or project files.
- Lint is `dotnet csharpier check .` (pinned version, via `dotnet tool restore`) plus `dotnet format style`/`analyzers` at info severity, so even IDE/CA suggestions fail it; CI, not a local run, is the source of truth. Prefer fixing a finding over suppressing it, and comment any suppression that's genuinely needed.
- `.cs` files use CRLF line endings (`.editorconfig`); csharpier flags LF files, which occasionally arrive via codegen, and `./scripts/format` fixes them.
- IDE churn (`.sln` header rewrites, added `this.` qualifiers, editor-specific `.gitignore` entries, whitespace-only diffs) is best reverted before committing.
- Warnings are errors and nullable reference types are on throughout `src/`. Other settings (target frameworks, `LangVersion`, `ImplicitUsings`) come from `src/Directory.Build.props`, and several projects override them. `ImplicitUsings`, for instance, is off in `Anthropic` but on in most platform packages and the examples, so follow the project you're in rather than assuming.
- The libraries multi-target modern .NET plus `netstandard2.0`, so build with an SDK at least as new as the newest target framework. Tests run on .NET and on `net472`; the `net472` run is what exercises the `netstandard2.0` build (on Windows in CI), so both sides of a `#if` get tested somewhere.
- `./scripts/test` starts a Node-based mock API server first (`./scripts/mock`, port 4010, or point `TEST_API_BASE_URL` elsewhere). Only the generated `Services` tests and their `*MultiClientTest` wrappers talk to it; everything else, including the generated `Models` tests, runs without it. Live tests against real cloud providers only run with `ANTHROPIC_LIVE=1`.
- CI's `./scripts/detect-breaking-changes` compiles `main`'s generated `Services`/`Models` tests against your branch. It only sees the generated API surface, so the author has to call out any break in hand-written public API (helpers, adapters, credentials, platform clients). If the job fails the same way on the base branch without your changes, the failure is pre-existing drift awaiting release, not something the PR did.
- Example projects target `net8.0`, should read credentials from the environment, and must be added to `examples/Anthropic.Examples.sln`: `./scripts/build` compiles the examples through that solution, and `./scripts/lint` fails if a project under `examples/` is missing from it. New user-facing helpers usually come with an example. User documentation lives outside this repo (see CONTRIBUTING.md), so note in the PR what needs documenting.

## Multi-targeting

- `#if NET` / `#if !NET` is the convention for TFM splits, wrapped around just the fragment that differs. The `*_OR_GREATER` symbols are easy to misjudge, so check which targets define a symbol before relying on one.
- Behaviour should be the same on every target. When an API is missing on netstandard2.0, use an equivalent that exists everywhere or add an internal shim (`src/Anthropic/Shims.cs`, `src/Anthropic/Core/HttpContentExtensions.cs`, `src/Anthropic.Bedrock/LocalShims.cs`) rather than compiling the behaviour out on one target. A guard around the missing `HttpStatusCode.TooManyRequests` once silently disabled 429 retries for every netstandard2.0 consumer; `(HttpStatusCode)429` would have kept them.
- Polyfilled attribute/compiler types stay `internal` (public copies collide with consumers' own polyfills), and types that ship as netstandard2.0 packages (`System.Collections.Immutable`, `System.Threading.Tasks.Extensions`) are referenced rather than polyfilled. `required`, `init`, `[NotNullWhen]` and friends compile on netstandard2.0 through `Shims.cs`. The other packages pick these up by compile-linking that file, so a project that doesn't link it doesn't have them.
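
A minimal sketch of both techniques: a cast that behaves identically on every target, and an `#if NET` split wrapped around only the call that differs. `PortableHttp` and its members are hypothetical names, not the repository's actual shims.

```csharp
using System.Net;
using System.Net.Http;
using System.Threading;
using System.Threading.Tasks;

// Hypothetical helper, for illustration only.
internal static class PortableHttp
{
    // The named enum member is missing on netstandard2.0; the cast compiles everywhere.
    private const HttpStatusCode TooManyRequests = (HttpStatusCode)429;

    internal static bool IsRateLimited(HttpStatusCode status) => status == TooManyRequests;

    internal static async Task<string> ReadBodyAsync(
        HttpContent content,
        CancellationToken cancellationToken
    )
    {
#if NET
        return await content.ReadAsStringAsync(cancellationToken).ConfigureAwait(false);
#else
        // No token overload on netstandard2.0, so check the token before starting the read.
        cancellationToken.ThrowIfCancellationRequested();
        return await content.ReadAsStringAsync().ConfigureAwait(false);
#endif
    }
}
```

The `#else` branch only observes cancellation before the read begins, so a shim like this narrows the gap between targets without fully closing it.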

## Code organization

- `Anthropic.Helpers` (with public sub-namespaces such as `Anthropic.Helpers.Beta` for the tool runner) is the curated helper surface users import, so new internal plumbing shouldn't be added directly to it. Cross-cutting internals go in `Anthropic.Core` (namespace and `src/Anthropic/Core/` directory; `JsonNodes`, `LazySseBody`, `StreamedToolInput` are precedents), and internals serving one feature go in an internal sub-folder/sub-namespace next to it (`Helpers/Fallbacks/*`).
- Public types placed in a namespace the SDK doesn't own (in practice `Microsoft.Extensions.AI`, MEAI) carry an `Anthropic` prefix so they can't collide with types the namespace owner adds later; `NamingConventionTest` enforces this, with `AIContentCacheExtensions` exempt because it predates the convention.
- The `Beta` prefix mirrors the API split: `client.Beta.*` services and the `Anthropic.Models.Beta.*` namespaces are the beta surface, and public helpers over beta-only types are named `Beta*`.
- A lot of hand-written logic exists twice, stable and beta (`AnthropicClientExtensions`/`AnthropicBetaClientExtensions`, `MessageContentAggregator`/`BetaMessageContentAggregator`, …), and the platform packages duplicate plumbing too (Bedrock and Vertex request validation and URL rewriting; SigV4 signing in both `Anthropic.Aws` and `Anthropic.Bedrock`). A fix usually has to be applied to every copy. Sharing the *logic* through an internal helper, as `StreamedToolInput` does for the aggregators, beats maintaining parallel copies. The stable and beta public API types themselves stay separate (no shared base types or unified models), so the two surfaces can evolve independently.
- For anything cross-SDK (environment variable and option names, header semantics, credential precedence, client-side policies like the non-streaming `max_tokens`/timeout guard, helper shapes such as aggregation returning the non-streaming `Message` type), matching the other SDKs is the default.
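
The stable/beta split with shared logic can be sketched as follows. Every type name here is hypothetical; the point is that the two public surfaces share an `internal` helper by composition and have no common base type.

```csharp
using System.Collections.Generic;
using System.Text;

// Hypothetical shared logic: a fix here reaches both surfaces.
internal sealed class FragmentBuffer
{
    private readonly SortedDictionary<int, StringBuilder> _blocks = new();

    internal void Append(int index, string text)
    {
        if (!_blocks.TryGetValue(index, out var builder))
        {
            _blocks[index] = builder = new StringBuilder();
        }
        builder.Append(text);
    }

    // Concatenates blocks in index order, regardless of arrival order.
    internal string Join() => string.Concat(_blocks.Values);
}

// Hypothetical stable surface.
public sealed record ExampleDelta(int Index, string Text);

public sealed class ExampleAggregator
{
    private readonly FragmentBuffer _buffer = new();

    public void Add(ExampleDelta delta) => _buffer.Append(delta.Index, delta.Text);

    public string Text => _buffer.Join();
}

// Hypothetical beta surface: separate types, free to evolve independently.
public sealed record BetaExampleDelta(int Index, string Text);

public sealed class BetaExampleAggregator
{
    private readonly FragmentBuffer _buffer = new();

    public void Add(BetaExampleDelta delta) => _buffer.Append(delta.Index, delta.Text);

    public string Text => _buffer.Join();
}
```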

## Exceptions

- Everything the SDK throws on its own behalf derives from `AnthropicException` (`Anthropic.Exceptions`), so callers can catch the family in one clause:
  - `AnthropicServiceException`: the service reported an error; carries the parsed `ErrorType` (`InvalidRequestError`, `RateLimitError`, `OverloadedError`, …) when the body names one.
    - `AnthropicApiException` is its non-2xx form, adding `StatusCode` and `ResponseBody`. `AnthropicExceptionFactory` picks the concrete subclass by status (`AnthropicBadRequestException`, `AnthropicUnauthorizedException`, `AnthropicForbiddenException`, `AnthropicNotFoundException`, `AnthropicUnprocessableEntityException`, `AnthropicRateLimitException`, otherwise `Anthropic4xxException`/`Anthropic5xxException`, otherwise `AnthropicUnexpectedStatusCodeException`).
    - `AnthropicSseException` is an `error` event arriving inside an otherwise successful stream.
  - `AnthropicIOException`: a transport failure wrapping the `HttpRequestException`; the client counts it as retryable.
  - `AnthropicInvalidDataException`: data that doesn't fit the models (JSON that won't deserialize, a failed `Validate()`, an absent required field, a wire shape a helper can't interpret). This is the type hand-written code throws most.
  - Plain `AnthropicException` with an actionable message for client-side configuration problems (a platform client that can't resolve a region, workspace, or credentials), and feature-specific subclasses such as `WorkloadIdentityException` where a family of failures deserves its own type.
- Deliberately outside that family:
  - Argument errors at public entry points are `ArgumentNullException`/`ArgumentException`.
  - Operations a platform client can't offer throw `NotSupportedException`.
  - Cancellation and client-side timeouts surface as `OperationCanceledException`/`TaskCanceledException`.
  - `BetaToolError` isn't a failure but the signal a tool implementation throws so the tool runner returns `is_error: true` content to the model.
- New code reuses these rather than adding types or throwing BCL exceptions for SDK conditions, keeps the original exception as `InnerException`, and leaves HTTP-status mapping to `AnthropicExceptionFactory`.
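
A minimal sketch of how these rules combine in a hand-written parser: a BCL exception for a bad argument, an SDK exception for bad data, and the original failure kept as `InnerException`. The two `Example*` exceptions are hypothetical stand-ins for `AnthropicException` and `AnthropicInvalidDataException` (their constructors are assumed), and `BlockParser` is a hypothetical helper.

```csharp
#nullable enable
using System;
using System.Text.Json;

// Hypothetical stand-ins; real code throws the existing Anthropic.Exceptions types.
public class ExampleSdkException : Exception
{
    public ExampleSdkException(string message, Exception? inner = null)
        : base(message, inner) { }
}

public sealed class ExampleInvalidDataException : ExampleSdkException
{
    public ExampleInvalidDataException(string message, Exception? inner = null)
        : base(message, inner) { }
}

// Hypothetical public entry point.
public static class BlockParser
{
    public static string ReadType(string json)
    {
        // Caller mistakes stay outside the SDK exception family.
        if (json is null)
        {
            throw new ArgumentNullException(nameof(json));
        }

        try
        {
            using var document = JsonDocument.Parse(json);
            var root = document.RootElement;
            if (
                root.ValueKind == JsonValueKind.Object
                && root.TryGetProperty("type", out var type)
                && type.ValueKind == JsonValueKind.String
                && type.GetString() is { } value
            )
            {
                return value;
            }
        }
        catch (JsonException e)
        {
            // Keep the parser's exception so its position details survive.
            throw new ExampleInvalidDataException("Content block is not valid JSON.", e);
        }

        throw new ExampleInvalidDataException("Content block has no string 'type' field.");
    }
}
```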

## Common mistakes

- **Rewriting the request to make it "work".** Don't hoist, merge, reorder, or drop parts of a request the caller built. Map inputs as-is and let the API reject what it doesn't support, so the caller gets an actionable 400 instead of silently different semantics. (Protocol translation in the platform adaptation handlers, such as moving `model` into the URL and `anthropic_version`/`anthropic_beta` into the body, is mapping, not rewriting.)
- **Inferring capabilities from model IDs.** Don't branch on model-name lists or prefixes: they go stale on the next launch and don't match Bedrock/Vertex/Foundry spellings or custom deployment names. Use an explicit option, or just send the request. (The accepted precedents are the exact-match tables mirrored verbatim from the other SDKs: the thinking-enabled deprecation warning and the non-streaming token limits.)
- **Throwing on data the SDK doesn't recognize.** API responses can contain enum values, block types, and fields this SDK version doesn't model. Enumerate the cases you handle and pass everything else through untouched, especially in streaming and middleware code, where an exception tears down the caller's response. Compare enums as `x.Value() == Enum.Member` or `x.Raw() == "wire_value"`, never through `ToString()` (it returns JSON, quotes included). For values the SDK doesn't know, `Value()` returns an undefined enum member, which can't be re-serialized.
- **Losing wire data on the way back to the API.** Models are raw-JSON-backed (`RawData`, `FromRawUnchecked`); when relaying API output into a new request, carry the raw data across rather than rebuilding from typed properties, which drops fields such as `caller`.
- **Sending `null` where the property should be omitted.** Request models are immutable, so build once and use `with` for conditional additions. `Prop = cond ? value : null` is harmless on most optional properties, where a `null` assignment is simply ignored. It is a trap on the ones the spec marks nullable (`ContextManagement`, `CacheControl`, `Container`, …): there the assigned `null` is sent as `"prop": null`, which the API may treat differently from an omitted property.
- **Streaming assumptions that don't hold.**
  - Not every block has deltas: some arrive complete in `content_block_start` (`redacted_thinking`, server-tool and MCP tool *results*, and new block types keep appearing), so default to passing whole blocks through.
  - `tool_use`, `server_tool_use`, and `mcp_tool_use` start with `input: {}` and stream the real JSON as `input_json_delta` fragments, which need folding back into the block and may be truncated when the stream stops early.
  - Per-block state is keyed and flushed by the event's `Index`, not "everything accumulated so far".
  - Cumulative usage fields on `message_delta` are nullable and shouldn't overwrite `message_start` values with null.
  - Some fields only arrive as deltas, not on the start block (a thinking `signature`, for example).
- **Clobbering headers.** `anthropic-beta` and the helper-telemetry header are comma-joined sets: append and de-duplicate rather than overwrite or emit a second header line (there is an existing merge helper in `Anthropic.Core`), and keep a single `User-Agent`. When a helper or adapter emits a feature that needs a beta flag, add it automatically, merged with the caller's `Betas`.
- **Leaking first-party credentials or dropping client options in platform clients.** The Bedrock, Vertex, Foundry, AWS, and Google Cloud clients do four things, and a new platform client needs all four:
  - Null out the base client's environment-resolved `ApiKey`/`AuthToken` so those never reach a third-party host.
  - Keep scheme, host and port (`Uri.Authority`) when rewriting URLs.
  - Honour `ClientOptions` (timeout, retries, headers) rather than `HttpClient` defaults.
  - Use the header/scheme casing the provider expects.
- **Disposing things the caller still needs, and other I/O slips.** Don't dispose (or `using`) a `CancellationTokenSource`, stream, or `HttpResponseMessage` that the returned object still depends on. A read may return fewer bytes than requested, so check the count; keep reads async and pass them the caller's `CancellationToken`. Library `await`s use `.ConfigureAwait(false)`, and the only console output is the existing user-facing warnings on `Console.Error`.
- **Unverified claims about the API.** Check doc comments, exception messages, and PR text that say "the API rejects X" or "model Y requires Z" against the official Claude API docs, not a third-party page or a bug report.
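
The `null`-versus-omitted trap is easier to see with a toy raw-backed model. `ExampleRequest` and `RequestBuilder` are hypothetical, and the storage is a simplification assumed for illustration: assigning a spec-nullable property records it even when the value is `null`.

```csharp
#nullable enable
using System;
using System.Collections.Immutable;
using System.Text.Json.Nodes;

// Hypothetical model; the generated models are more involved.
internal sealed record ExampleRequest
{
    private readonly ImmutableSortedDictionary<string, string?> _raw =
        ImmutableSortedDictionary.Create<string, string?>(StringComparer.Ordinal);

    public string? Model
    {
        get => _raw.TryGetValue("model", out var value) ? value : null;
        init => _raw = _raw.SetItem("model", value);
    }

    // Mimics a spec-nullable property: any assignment, including null, reaches the wire.
    public string? Container
    {
        get => _raw.TryGetValue("container", out var value) ? value : null;
        init => _raw = _raw.SetItem("container", value);
    }

    public string ToJson()
    {
        var body = new JsonObject();
        foreach (var pair in _raw)
        {
            body[pair.Key] = pair.Value;
        }
        return body.ToJsonString();
    }
}

// Hypothetical call sites.
internal static class RequestBuilder
{
    // Trap: a null container is written as an explicit JSON null.
    internal static ExampleRequest Inline(string? container) =>
        new() { Model = "m", Container = container };

    // Preferred: the property is only assigned when there is a value.
    internal static ExampleRequest Conditional(string? container)
    {
        var request = new ExampleRequest { Model = "m" };
        return container is null ? request : request with { Container = container };
    }
}
```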
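
A minimal sketch of the streaming rules: state keyed by event index, whole blocks passed through when no deltas arrive, and `input_json_delta` fragments folded back into `input`. `BlockAssembler` is hypothetical, and keeping the start block's `input` on truncation is an assumed policy, not necessarily what `StreamedToolInput` does.

```csharp
#nullable enable
using System.Collections.Generic;
using System.Text;
using System.Text.Json;
using System.Text.Json.Nodes;

// Hypothetical assembler over raw JSON blocks.
internal sealed class BlockAssembler
{
    private readonly Dictionary<int, (JsonObject Block, StringBuilder Input)> _open = new();

    // content_block_start: keep the whole block, whatever its type.
    internal void Start(int index, JsonObject block) =>
        _open[index] = (block, new StringBuilder());

    // input_json_delta: fragments for an unknown index are ignored rather than thrown on.
    internal void AppendInputJson(int index, string partialJson)
    {
        if (_open.TryGetValue(index, out var entry))
        {
            entry.Input.Append(partialJson);
        }
    }

    // content_block_stop: flush only this index, or return null if it was never started.
    internal JsonObject? Stop(int index)
    {
        if (!_open.TryGetValue(index, out var entry))
        {
            return null;
        }
        _open.Remove(index);

        if (entry.Input.Length > 0)
        {
            try
            {
                entry.Block["input"] = JsonNode.Parse(entry.Input.ToString());
            }
            catch (JsonException)
            {
                // Assumed policy: truncated input leaves the start block's input in place.
            }
        }
        return entry.Block;
    }
}
```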
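
The header rule (append, de-duplicate, emit one line) looks roughly like this. `HeaderSets.Append` is a hypothetical name used to show the semantics; SDK code should call the existing merge helper in `Anthropic.Core` instead.

```csharp
#nullable enable
using System;
using System.Collections.Generic;
using System.Linq;
using System.Net.Http;

// Hypothetical helper for comma-joined set headers such as anthropic-beta.
internal static class HeaderSets
{
    internal static void Append(
        HttpRequestMessage request,
        string name,
        IEnumerable<string> additions
    )
    {
        var existing = request.Headers.TryGetValues(name, out var values)
            ? values
            : Enumerable.Empty<string>();

        // Materialize the merged tokens before the header is removed.
        var merged = existing
            .Concat(additions)
            .SelectMany(value => value.Split(','))
            .Select(token => token.Trim())
            .Where(token => token.Length > 0)
            .Distinct(StringComparer.Ordinal)
            .ToList();

        // Replace every previous value with a single comma-joined one.
        request.Headers.Remove(name);
        if (merged.Count > 0)
        {
            request.Headers.TryAddWithoutValidation(name, string.Join(",", merged));
        }
    }
}
```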
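
For URL rewriting in platform clients, a minimal sketch of why `Uri.Authority` matters: it includes a non-default port, while `Uri.Host` does not. `UrlRewriter` is hypothetical, and carrying the query string across is an assumption that may not suit every provider.

```csharp
using System;

// Hypothetical helper, for illustration only.
internal static class UrlRewriter
{
    // newPath is assumed to start with '/'. Scheme, host, port, and query are preserved.
    internal static Uri WithPath(Uri original, string newPath) =>
        new($"{original.Scheme}://{original.Authority}{newPath}{original.Query}");
}
```

Building the URL from `Host` would send a request aimed at the mock server on port 4010 to the scheme's default port instead.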

## Style notes

- Type safety comes first. Bypassing the type system (null-forgiving `!`, casting around the compiler, `object`/reflection, or manipulating raw JSON where typed models exist) is occasionally necessary but usually a sign something should be restructured: pattern-match once and pass the validated value on, and capture nullable values with a pattern instead of `?.` followed by `.Value`.
- Immutable things should actually be immutable. A mutable collection exposed through a read-only interface can be cast back, so wrap it (`ReadOnlyDictionary`, as `SseAggregator` does) or use the frozen collections the models use; don't hand out references that let callers mutate state presented as fixed.
- Public entry points guard reference arguments with `ArgumentNullException` (tests pin those); past that boundary, values the signature declares non-nullable don't need re-checking. Data that turns out absent or malformed at runtime (API payloads, raw JSON, URI segments) gets a descriptive `AnthropicInvalidDataException` (see Exceptions) rather than an NRE.
- Avoid `@`-escaped identifiers (`@event` → `events`/`streamEvent`).
- A small constructor plus `required init` properties reads better than a long positional parameter list; when you hold the concrete variant type, the implicit conversions on unions and enums make `new(...)` wrappers unnecessary.
- Keyed lookups come as a pair: `TryGetX` returning `null`/`false`, and `GetX` throwing `KeyNotFoundException` via the `Try` variant.
- `sealed` unless designed for inheritance; `internal` unless deliberately public (`Anthropic`, `Anthropic.Bedrock`, and `Anthropic.Mcp` grant the test project `InternalsVisibleTo`; add it to another project if you need it).
- `/// <inheritdoc/>` on overrides; XML docs using `<c>`/`<see>` rather than Markdown.
- Changing an existing public signature is a breaking change even where `detect-breaking-changes` can't see it; an added overload usually isn't.
- Explicit `StringComparison` (ordinal for protocol tokens); LINQ set operations over hand-rolled `Contains` loops; `static readonly` for shared immutable data.
- New siblings follow the existing shape: aggregators get a `CollectAsync` extension like `SseAggregatorExtensions`, MEAI passthroughs use `AdditionalProperties[nameof(Tool.X)]`, per-content options use `anthropic:`-prefixed keys like `WithCacheControl`, and MEAI values go through `AIJsonUtilities.DefaultOptions.GetTypeInfo(...)` rather than reflection-based serialization. "How do we already do this elsewhere?" is usually the first review question.
- Comments and XML docs are welcome where they explain something non-obvious (an invariant, a wire-format reason, a race, why a `#if` split or a suppression exists) and unnecessary where they restate what the code plainly does. Capitalized sentence style.
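
A small sketch combining several of these conventions: a `sealed` type, an argument guard at the public boundary, a `ReadOnlyDictionary` wrapper over a private copy, ordinal comparison, and a `TryGetX`/`GetX` pair. `ToolDescriptions` and its members are hypothetical.

```csharp
#nullable enable
using System;
using System.Collections.Generic;
using System.Collections.ObjectModel;

/// <summary>Hypothetical lookup of tool descriptions keyed by tool name.</summary>
public sealed class ToolDescriptions
{
    public ToolDescriptions(IDictionary<string, string> descriptions)
    {
        if (descriptions is null)
        {
            throw new ArgumentNullException(nameof(descriptions));
        }

        // Copy so the caller's later edits don't leak in; wrap so a cast can't mutate the copy.
        All = new ReadOnlyDictionary<string, string>(
            new Dictionary<string, string>(descriptions, StringComparer.Ordinal)
        );
    }

    public IReadOnlyDictionary<string, string> All { get; }

    /// <summary>Returns <c>null</c> when no tool has the given name.</summary>
    public string? TryGetDescription(string name)
    {
        if (name is null)
        {
            throw new ArgumentNullException(nameof(name));
        }
        return All.TryGetValue(name, out var description) ? description : null;
    }

    /// <summary>Throws <see cref="KeyNotFoundException"/> when no tool has the given name.</summary>
    public string GetDescription(string name) =>
        TryGetDescription(name) ?? throw new KeyNotFoundException($"No tool named '{name}'.");
}
```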

## Tests

- A behaviour change comes with a test that fails before and passes after; new internal classes get unit tests of their own rather than only end-to-end coverage.
- Hand-written tests are plain xunit classes (arrange / act / assert) and don't inherit `TestBase`, which is the base for the generated tests. `Xunit` is a global using; async SDK calls take `TestContext.Current.CancellationToken`.
- Hand-written tests go outside `Services/` and `Models/`; the only exceptions are the `*MultiClientTest` wrappers, which subclass the generated service tests. `detect-breaking-changes` compiles `main`'s copies of those two folders, not the branch's, so a test there that stops compiling can't be fixed on a branch.
- Generated `*ServiceTest` methods that have a `[Theory] + [AnthropicTestClients]` wrapper in a `*MultiClientTest` run against every client flavour and have their own `[Fact]` removed. The rest keep `[Fact]` and run once against the default client, and `[Fact(Skip = …)]` methods stay as they are (the mock can't serve those endpoints). Codegen re-adds `[Fact]` to regenerated methods, and `GeneratedTestConformanceTest` only warns about that rather than failing, so strip the attribute from wrapped methods again after a codegen update.
- MEAI adapter tests go in `AnthropicClientExtensionsTestsBase` so they run against both adapters; only flavour-specific cases live in the derived classes.
- Tests that mutate environment variables join `[Collection("EnvVarMutating")]` (defined with parallelization disabled). Tests that redirect `Console.Error` share `[Collection("console stderr")]` so they don't interleave with each other. Both kinds restore what they change.
- For request-shaping code, asserting on the exact wire request (body and headers) is what makes the test meaningful; fixtures shouldn't enshrine shapes the real API would reject. Headers captured from a real socket arrive comma-folded into one line.
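
One way to restore an environment variable even when an assertion throws is a disposable scope. `EnvVarScope` is a hypothetical helper, not an existing test utility.

```csharp
#nullable enable
using System;

// Hypothetical test helper: sets a process variable and restores it on dispose.
internal sealed class EnvVarScope : IDisposable
{
    private readonly string _name;
    private readonly string? _original;

    public EnvVarScope(string name, string? value)
    {
        _name = name;
        _original = Environment.GetEnvironmentVariable(name);
        Environment.SetEnvironmentVariable(name, value);
    }

    // A null original means the variable was unset, and setting null removes it again.
    public void Dispose() => Environment.SetEnvironmentVariable(_name, _original);
}
```

The scope only handles restoration; the test class still needs `[Collection("EnvVarMutating")]`, because environment variables are shared by the whole process.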
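
For wire-level assertions, a minimal sketch of an in-process handler that records the outgoing body and request headers. `CapturingHandler` is hypothetical, the canned `{}` response is a placeholder, and how the handler is wired into the client under test is left out.

```csharp
#nullable enable
using System;
using System.Collections.Generic;
using System.Linq;
using System.Net;
using System.Net.Http;
using System.Threading;
using System.Threading.Tasks;

// Hypothetical test double: records the last request instead of sending it.
internal sealed class CapturingHandler : HttpMessageHandler
{
    public string? Body { get; private set; }

    // Values stay separate per header, so a value added twice is visible to assertions.
    public Dictionary<string, string[]> Headers { get; } = new(StringComparer.OrdinalIgnoreCase);

    /// <inheritdoc/>
    protected override async Task<HttpResponseMessage> SendAsync(
        HttpRequestMessage request,
        CancellationToken cancellationToken
    )
    {
        cancellationToken.ThrowIfCancellationRequested();

        // Read now, since the content may be disposed once the call returns.
        Body = request.Content is { } content
            ? await content.ReadAsStringAsync().ConfigureAwait(false)
            : null;

        Headers.Clear();
        foreach (var header in request.Headers)
        {
            Headers[header.Key] = header.Value.ToArray();
        }

        // Placeholder response; a real fixture should match a shape the API returns.
        return new HttpResponseMessage(HttpStatusCode.OK) { Content = new StringContent("{}") };
    }
}
```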

## Commits and pull requests

- Conventional Commits drive release-please and the changelog (`feat(scope):`, `fix(scope):`, `chore`, `docs`, `refactor`, …).
- A `!` or `BREAKING CHANGE:` footer makes release-please cut a major version of `Anthropic` (a minor for the pre-1.0 platform packages). Major bumps are rare and a maintainer call. A small, technically breaking change doesn't warrant one; describe the compatibility impact in the PR instead.
- One logical change per PR, against the current default branch, with formatting-only churn (line-ending fixes included) in its own commit; big mixed PRs tend to get sent back to be split.
- A good PR description says what was wrong (a short before/after helps), what changed, and what gives confidence (the failing-then-passing test plus any manual verification). It also calls out behaviour changes and anything left unverified.
