## Contributing to documentation

The documentation for this SDK lives at [platform.claude.com/docs/en/api/sdks/csharp](https://platform.claude.com/docs/en/api/sdks/csharp). To suggest changes, open an issue.

## Setting up the environment

To set up the repository, run:

```sh
$ ./scripts/bootstrap
$ ./scripts/build
```

These scripts install the required dependencies and build the SDK.

## Modifying/Adding code

Most of the SDK is generated code. Manual modifications persist between generations, but they may
cause merge conflicts with changes from the generator. The generator never modifies the contents of
the `examples/` directory.
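
To see which of your changes could conflict with regenerated code, you can list the files you changed outside `examples/`. This is a minimal sketch, assuming the base branch is named `main`; the helper name `files_at_risk` is hypothetical and not part of this repository.

```sh
# Hypothetical helper: print files committed on the current branch that are
# outside examples/, the directory the generator never modifies.
files_at_risk() {
  # Assumption: the base branch is "main" unless another name is passed.
  base="${1:-main}"
  # "base...HEAD" diffs HEAD against its merge base with the base branch.
  # grep exits non-zero when it prints nothing, so treat that as success.
  git diff --name-only "$base...HEAD" | grep -v '^examples/' || true
}
```

Run `files_at_risk` from inside the repository. The list is conservative: not every file outside `examples/` is necessarily generated.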

## Using the repository from source

To use a local copy of this library in another project, run the following from that project's directory to add a project reference to the SDK's `src/Anthropic` directory:

```sh
$ dotnet add reference /path/to/sdk/src/Anthropic
```
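
If you would rather name the consuming project explicitly and confirm the result, the same command can be wrapped as in this minimal sketch. It assumes `dotnet` is on your `PATH`; the helper name `use_local_sdk` and its arguments are hypothetical.

```sh
# Hypothetical helper: add a reference to a local SDK checkout, then list
# the project's references so you can confirm it was added.
use_local_sdk() {
  project="$1"   # project file that should consume the SDK
  sdk_root="$2"  # root directory of the local SDK checkout

  # Fail early with a clear message if the checkout path is wrong.
  if [ ! -d "$sdk_root/src/Anthropic" ]; then
    echo "not found: $sdk_root/src/Anthropic" >&2
    return 1
  fi

  # Assumption: dotnet is on PATH. List only if the add step succeeded.
  dotnet add "$project" reference "$sdk_root/src/Anthropic" &&
    dotnet list "$project" reference
}
```

For example, `use_local_sdk MyApp.csproj /path/to/sdk`, where `MyApp.csproj` is a placeholder for your own project file.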

## Formatting and linting

To format and lint the code, run:

```sh
$ ./scripts/format
$ ./scripts/lint
```

## Running tests

To run the tests, use:

```sh
$ ./scripts/test
```
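
The format, lint, and test scripts can be chained so that the first failure stops the run. This is a minimal sketch, assuming each script exits with a non-zero status on failure; the helper name `run_checks` and the order of the steps are assumptions, not project requirements.

```sh
# Hypothetical helper: run the repository scripts in order from the repo root.
run_checks() {
  # Assumption: format first, so lint and test see the formatted code.
  for step in format lint test; do
    echo "==> $step"
    # Assumption: each script exits non-zero on failure; stop at the first one.
    "./scripts/$step" || { echo "failed: $step" >&2; return 1; }
  done
}
```

Call `run_checks` from the repository root.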

## License

By contributing to this repository, you agree that your contributions are licensed under the Apache License, Version 2.0 (see [LICENSE](LICENSE)).
