# Anthropic SDK for C#

[![NuGet Version](https://img.shields.io/nuget/v/Anthropic.svg)](https://www.nuget.org/packages/Anthropic)

> [!IMPORTANT]
> Starting with version 10, the `Anthropic` package is the official Anthropic SDK for C#. Versions 3.x and earlier of the package were the community-built tryAGI SDK, which has moved to [`tryAGI.Anthropic`](https://www.nuget.org/packages/tryagi.Anthropic/). To keep using that client in your project, update your package reference to `tryAGI.Anthropic`.
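
One way to update that reference is with the `dotnet` CLI. This is a minimal sketch, assuming the project file references `Anthropic` directly; the function name `switch_to_tryagi` is hypothetical.

```bash
# Hypothetical helper: replace the Anthropic package reference with tryAGI.Anthropic.
# Assumes the given project file references Anthropic directly.
switch_to_tryagi() {
  local project="$1"

  # Add the community package only if the old reference was removed successfully.
  dotnet remove "$project" package Anthropic &&
    dotnet add "$project" package tryAGI.Anthropic
}
```

For example, run `switch_to_tryagi MyApp.csproj`, where `MyApp.csproj` is a placeholder for your project file. With no `--version` option, `dotnet add package` picks the latest stable release, so check that your code still builds afterward.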

The Anthropic SDK for C# provides access to the [Claude API](https://docs.anthropic.com/en/api/) from C# applications.

## Documentation

Full documentation is available at **[platform.claude.com/docs/en/api/sdks/csharp](https://platform.claude.com/docs/en/api/sdks/csharp)**.

## Installation

```bash
dotnet add package Anthropic
```

## Getting started

```csharp
using System;
using Anthropic;
using Anthropic.Models.Messages;

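// Create a client with the default configuration.
AnthropicClient client = new();

// Describe the request: output token limit, conversation, and model.
MessageCreateParams parameters = new()
{
    MaxTokens = 1024,
    Messages = [new UserMessageParam("Hello, Claude")],
    Model = Model.ClaudeOpus5_6,
};

// Send the request and wait for the response.
var message = await client.Messages.Create(parameters);

Console.WriteLine(message);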
```
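
To try the snippet above, you can place it in a new console project. The sketch below assumes that the default client reads its API key from an `ANTHROPIC_API_KEY` environment variable (confirm this in the full documentation) and that you have the .NET 8 SDK or later, since the snippet's `[...]` collection expression needs C# 12. The function name `run_sample` is hypothetical.

```bash
# Hypothetical helper: scaffold a console project around a saved snippet and run it.
run_sample() {
  local snippet="$1" dir="$2"

  # Assumption: the default client reads its key from ANTHROPIC_API_KEY.
  if [ -z "${ANTHROPIC_API_KEY:-}" ]; then
    echo "ANTHROPIC_API_KEY is not set" >&2
    return 1
  fi

  # Create the project, overwrite the template's Program.cs with the snippet,
  # then add the package and run from inside the project directory.
  dotnet new console --output "$dir" &&
    cp "$snippet" "$dir/Program.cs" &&
    (cd "$dir" && dotnet add package Anthropic && dotnet run)
}
```

For example, save the snippet as `hello.cs`, export your key, and run `run_sample hello.cs HelloClaude` (both names are placeholders). Passing the key through the environment keeps it out of source control.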

## Requirements

This library requires .NET Standard 2.0 or later.

## Contributing

See [CONTRIBUTING.md](./CONTRIBUTING.md).

## License

This project is licensed under the Apache License, Version 2.0. See the [LICENSE](LICENSE) file for details. Versions released before the change from the MIT License, and third-party contributions merged before it, remain under the MIT License. See [LICENSE-MIT](LICENSE-MIT).
