# Review instructions

## Report these as Important, in addition to functional bugs

- A violation of this repository's `CLAUDE.md`. Quote the rule
- A new public name, parameter or option that the PR description does not list
- A new hand-written public name, parameter or option with a word in the wrong
  case, unless it overrides or implements an existing one, or matches the same
  option on another client. In PascalCase and camelCase:
  - An initialism must be written like a word (`ApiKey`, `AwsClient`), unless
    it has two letters (`IPAddress`). Write `Id` and `Ids`, even where
    generated code has `ID`
  - A product name that isn't an initialism must keep its capitals (`GitLab`)
- A behavior change that still applies with the PR's feature switched off
- A client-side copy of validation that the API does
- A new runtime check that the code could go on without: either a check of an
  API response, including a model's tool input, or a type check of input the
  caller's types cover, even in a language that doesn't enforce them. A clearer
  error for a value that would fail anyway isn't a reason to add one, and
  neither is being more idiomatic or more robust. This rule doesn't cover:
  - A null check on an optional value
  - A check of a value that decides a security or permission question
  - A tool runner parsing a model's tool input into the tool's declared type
  - A check before reading into an error body that may not be an object, where
    that read would otherwise throw. The fields it reads still pass through
    as-is
- Code that validates, reorders, defaults or drops part of a request the caller
  built
- Code that fails on an enum member, union variant or field this version does
  not know
- A fix made to only one copy of logic that exists more than once
- A behavior change with no test that fails before it and passes after
- A hand-written list of fields, variants or names that generated code also
  carries, where a missed member would cause a bug, with no tripwire test (one
  that fails when the list misses a member the generated code has)
- A comment that restates the code, or that runs past three lines on a symbol
  that is not public
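
A minimal sketch of code that should pass two of these rules: it doesn't fail
on an unknown enum member, and its hand-written list has a tripwire. `JobState`,
`JobStates` and the wire names are hypothetical, not names from this repository.

```csharp
using System;
using System.Collections.Generic;
using System.Linq;

// Hypothetical stand-in for an enum the generator writes.
public enum JobState
{
    Queued,
    Running,
    Done,
}

// Hypothetical hand-written helper.
public static class JobStates
{
    // Duplicates the generated members, so it can drift out of date.
    public static readonly IReadOnlyDictionary<string, JobState> ByWireName =
        new Dictionary<string, JobState>
        {
            ["queued"] = JobState.Queued,
            ["running"] = JobState.Running,
            ["done"] = JobState.Done,
        };

    // A value from a newer API version passes through instead of throwing.
    public static string Label(string wireName) =>
        ByWireName.TryGetValue(wireName, out var state) ? state.ToString() : wireName;

    // The tripwire: non-empty once the enum gains a member the map lacks.
    public static IReadOnlyList<JobState> Unmapped() =>
        Enum.GetValues(typeof(JobState))
            .Cast<JobState>()
            .Except(ByWireName.Values)
            .ToList();
}
```

A test would assert that `Unmapped()` is empty. It reads the members from the
enum itself, so a regeneration that adds one fails the test.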

## Don't report these

- A missing runtime check of an API response, a missing runtime type check of
  input the caller's types cover, or missing client-side validation. Don't
  suggest one as an idiom or for robustness. The exceptions are:
  - A value that decides a security or permission question
  - A read into an error body that may not be an object, where that read would
    otherwise throw. The fields it reads still pass through as-is
- What an application can do to its own process, credentials or telemetry
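
A minimal sketch of the error-body exception, assuming the body is already
parsed with `System.Text.Json`. `ErrorBodies`, `ReadMessage` and the `message`
field are hypothetical.

```csharp
#nullable enable
using System.Text.Json.Nodes;

// Hypothetical helper; the "message" field name is an assumption.
public static class ErrorBodies
{
    // Indexing a string or array node by name throws, so the object check is
    // needed. The field itself is returned unchecked, whatever its type.
    public static JsonNode? ReadMessage(JsonNode? body) =>
        body is JsonObject obj && obj.TryGetPropertyValue("message", out var message)
            ? message
            : null;
}
```

The check guards only the read. Going on to require that `message` is a string
would be a runtime check of an API response, which the exception doesn't cover.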

## This repository's own rules

The generator writes everything in this file outside this section. Rules for
reviewing this repository's hand-written code go here, and a change anywhere
else in the file belongs in the generator.

### Report these as Important, in addition to functional bugs

- A platform client (a class deriving from `AnthropicClient`) that lacks any of:
  - `ShouldAutoResolveCredentials => false`
  - A `WithOptions` override that returns a new instance of the same class
    built with the same credentials
  - `BackendAdaptationHandler` and `OpenTelemetrySource` set in both the public
    constructor and the private one `WithOptions` calls
- `.Result`, `.Wait()` or `.GetAwaiter().GetResult()` on an unfinished task,
  outside a synchronous `Stream` or `Dispose` override
- An `await` with no `.ConfigureAwait(false)` in a library project under `src/`.
  This rule doesn't cover `await foreach`, `src/Anthropic.Tests` or `examples/`

### Don't report these

- A null-forgiving `!` in `src/Anthropic.Tests`
- `#pragma warning disable CS0809` around an `[Obsolete(..., true)]` override on
  a platform client
- `JsonObject` reads and edits of wire events in
  `src/Anthropic/Helpers/Fallbacks`, which keep fields this version does not
  model
- Reading a field through `RawData`, `TryGetProperty` or another string key
  where the generated property would throw `AnthropicInvalidDataException` on an
  absent, malformed or unknown value, in code that must not throw, such as
  streaming, middleware or fallback code
- A target-framework `#if` with no `#else` that only adds an overload, or
  passes an argument `netstandard2.0` lacks
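
A minimal sketch of three patterns from this list that shouldn't be reported: a
`JsonObject` edit, a string-key read that doesn't throw, and an `#if` with no
`#else`. `WireEvents`, its methods and the `model` and `type` fields are
hypothetical, and `#if NET` is the repository's convention for target-framework splits.

```csharp
#nullable enable
using System.Net.Http;
using System.Text.Json;
using System.Text.Json.Nodes;
using System.Threading;
using System.Threading.Tasks;

// Hypothetical helper; the field names are assumptions.
public static class WireEvents
{
    // Editing the parsed object keeps fields this version does not model.
    public static string SetModel(string json, string model)
    {
        if (JsonNode.Parse(json) is not JsonObject obj)
        {
            return json;
        }

        obj["model"] = model;
        return obj.ToJsonString();
    }

    // An absent or malformed value yields null instead of an exception.
    public static string? TryReadType(JsonElement element) =>
        element.ValueKind == JsonValueKind.Object
        && element.TryGetProperty("type", out var type)
        && type.ValueKind == JsonValueKind.String
            ? type.GetString()
            : null;

    // netstandard2.0 has only the parameterless overload, so no #else is needed.
    public static async Task<string> ReadBodyAsync(
        HttpContent content,
        CancellationToken cancellationToken
    )
    {
        return await content
            .ReadAsStringAsync(
#if NET
                cancellationToken
#endif
            )
            .ConfigureAwait(false);
    }
}
```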
